# Set up the Microsoft 365 connector
Source: https://claude.com/docs/government/connectors/microsoft-365

Register a Microsoft Entra application for the Microsoft 365 connector in Claude Desktop, choose its read and write permissions, and fix sign-in errors.

> **Who this is for:** Organization owners and tenant administrators who want Claude to reach their agency's Microsoft 365 content, and who can register an application in Microsoft Entra ID (or can work with someone who can).

The Microsoft 365 connector lets Claude Desktop read and search your agency's Outlook mail, calendar, and OneDrive and SharePoint files, and read Teams chats. With the [write permissions](#write-access) you choose, it can also send mail, change calendar events, create or replace files, and post in Teams.

The connector runs locally on each member's machine: when a member signs in with their own Microsoft account, Claude Desktop calls Microsoft Graph directly from their device, so those calls and the member's sign-in tokens stay between their device and Microsoft and never pass through any Anthropic service. What Claude reads into a conversation is then handled like anything else the member sends to Claude.

Because each member signs in individually, Claude can only reach content that the signed-in member can already open in Microsoft 365. Your existing Microsoft 365 permissions, sharing rules, and Conditional Access policies apply unchanged.

Setup has two parts. First, someone with administrator access in Microsoft Entra ID registers an application in your Microsoft tenant. Then you enter that application's details on the **Microsoft 365** card on the [Config](/docs/government/org-admin/configuration) page.

Claude for Microsoft 365, the add-in for Excel, Word, and PowerPoint, is a separate product with [its own setup](/docs/government/deploy-microsoft-365/configure).

## Before you start

You need someone with the **Cloud Application Administrator**, **Application Administrator**, or **Global Administrator** role in your Microsoft Entra tenant. That person registers the application and approves the Microsoft Graph permissions for your whole tenant. If that isn't you, send them the [Register an application in Microsoft Entra](#register-an-application-in-microsoft-entra) section below and the permissions you plan to select under [**Access**](#choose-which-microsoft-365-permissions-to-allow). You can fill in the Config page form once they send you the application's client ID and tenant ID and tell you which Microsoft cloud the tenant is in.

## Register an application in Microsoft Entra

For the portal screens in more detail, see the first step of [Set up the local connector](/docs/third-party/claude-desktop/connectors-m365-local#set-up-the-local-connector) in the Claude Desktop documentation.

Microsoft 365 GCC (the standard Government Community Cloud) uses the commercial Microsoft Entra service, so follow the steps below unchanged and leave **Azure cloud** set to **Commercial** when you [configure the connector on the Config page](#configure-the-connector-on-the-config-page).

GCC High and DoD tenants use the Azure Government cloud instead. Register the application at `https://entra.microsoft.us` (or `https://portal.azure.us`) rather than `entra.microsoft.com`, and select the matching **Azure cloud** value when you [configure the connector on the Config page](#configure-the-connector-on-the-config-page).
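The easy mistake here is treating GCC as a government cloud. This minimal sketch restates the rules above as a lookup from tenant type to the admin center URL and the **Azure cloud** value. The dictionary keys and the `setup_for` helper are hypothetical names for illustration, not part of any product.

```python
# Hypothetical lookup: the keys and helper name are illustrative only.
# Each value is (admin center URL, "Azure cloud" value on the Config page).
CLOUD_SETUP = {
    "Commercial": ("https://entra.microsoft.com", "Commercial"),
    "GCC": ("https://entra.microsoft.com", "Commercial"),  # commercial Entra service
    "GCC High": ("https://entra.microsoft.us", "US Government GCC-High"),
    "DoD": ("https://entra.microsoft.us", "US Government DoD"),
}


def setup_for(tenant_type: str) -> tuple[str, str]:
    """Return where to register the app and which Azure cloud value to select."""
    try:
        return CLOUD_SETUP[tenant_type]
    except KeyError:
        raise ValueError(f"unknown tenant type: {tenant_type!r}") from None


print(setup_for("GCC"))  # ('https://entra.microsoft.com', 'Commercial')
```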

**1. Create the app registration**

1. In the [Microsoft Entra admin center](https://entra.microsoft.com), open **App registrations** from the left navigation and select **+ New registration**.
2. Under **Supported account types**, choose **Single tenant only - \{your organization}**. Older versions of the portal label this option **Accounts in this organizational directory only (Single tenant)**.
3. Leave **Redirect URI** blank for now, and select **Register**.

**2. Add the redirect URIs**

On the **Authentication** page, add these three redirect URIs under **Mobile and desktop applications** (the Windows, UWP, and Console card, not the iOS/macOS card). Replace `APPLICATION_CLIENT_ID` with the **Application (client) ID** shown on the application's Overview page.

```text
http://localhost
ms-appx-web://Microsoft.AAD.BrokerPlugin/APPLICATION_CLIENT_ID
msauth.com.anthropic.claudefordesktop://auth
```

The `http://localhost` URI is the standard loopback redirect for browser sign-in. When a member signs in through their browser, Microsoft Entra sends the response to a temporary listener on the member's own machine, so it never leaves the device. The other two URIs let Claude Desktop sign in through the operating system's account broker on Windows and macOS devices that meet the [brokered sign-in requirements](#brokered-sign-in-requirements). Brokered sign-in carries the device-identity claim that Conditional Access policies such as **Require compliant device** evaluate, so register all three now even if you are not sure you need them.
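Only the Windows broker URI depends on your application. As a minimal sketch, the following fills in the client ID and rejects a value that isn't a GUID, such as the unreplaced placeholder. The `redirect_uris` helper and the sample ID are hypothetical.

```python
import uuid


# Hypothetical helper, for illustration only.
def redirect_uris(client_id: str) -> list[str]:
    """Return the three URIs to add under Mobile and desktop applications."""
    normalized = str(uuid.UUID(client_id))  # raises ValueError if not a GUID
    return [
        "http://localhost",  # browser sign-in (loopback)
        f"ms-appx-web://Microsoft.AAD.BrokerPlugin/{normalized}",  # Windows broker
        "msauth.com.anthropic.claudefordesktop://auth",  # macOS broker
    ]


# Made-up client ID; use the one from your application's Overview page.
for uri in redirect_uris("11111111-2222-3333-4444-555555555555"):
    print(uri)
```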

> [!NOTE]
>
> All three URIs must be under **Mobile and desktop applications**, not **Web**. After you save, Entra may display the `msauth.com.anthropic.claudefordesktop://auth` URI under a separate **iOS/macOS** section. That's expected, since both sections are public-client platforms. To double-check, open **Manage > Manifest** and confirm the three URIs appear under `publicClient.redirectUris` rather than `web.redirectUris`. If the list also contains `msauth.com.anthropic.claudefordesktop.helper://auth`, remove that entry. Claude Desktop does not use it.
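The manifest check in the note can be scripted. This minimal sketch assumes you copied the JSON from **Manage > Manifest** and that it has the `publicClient.redirectUris` and `web.redirectUris` properties named above. The `check_redirect_uris` helper, the sample manifest, and the client ID are hypothetical.

```python
import json

HELPER_URI = "msauth.com.anthropic.claudefordesktop.helper://auth"


# Hypothetical helper, for illustration only.
def check_redirect_uris(manifest: dict, client_id: str) -> list[str]:
    """Return one line per redirect URI problem; an empty list means none found."""
    expected = [
        "http://localhost",
        f"ms-appx-web://Microsoft.AAD.BrokerPlugin/{client_id}",
        "msauth.com.anthropic.claudefordesktop://auth",
    ]
    # Treat a missing or null section as an empty list of URIs.
    public = (manifest.get("publicClient") or {}).get("redirectUris") or []
    web = (manifest.get("web") or {}).get("redirectUris") or []

    problems = []
    for uri in expected:
        if uri in web:
            problems.append(f"move out of Web: {uri}")
        elif uri not in public:
            problems.append(f"add: {uri}")
    if HELPER_URI in public:
        problems.append(f"remove: {HELPER_URI}")
    return problems


# Made-up manifest fragment with the loopback URI under the wrong platform.
sample = json.loads("""{
  "publicClient": {"redirectUris": [
    "ms-appx-web://Microsoft.AAD.BrokerPlugin/11111111-2222-3333-4444-555555555555",
    "msauth.com.anthropic.claudefordesktop://auth"
  ]},
  "web": {"redirectUris": ["http://localhost"]}
}""")
print(check_redirect_uris(sample, "11111111-2222-3333-4444-555555555555"))
# ['move out of Web: http://localhost']
```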

**3. Allow public client flows**

Still under **Authentication**, set **Allow public client flows** to **Yes**, and select **Save**. Claude Desktop signs in as a public client with no client secret. If this setting is off, brokered sign-in on managed devices fails with Entra error `AADSTS7000218`.

> [!WARNING]
>
> Setting **Allow public client flows** to **Yes** also permits the device-code sign-in flow, which attackers can abuse for phishing. A Conditional Access policy scoped to **All resources** can block that flow. A policy scoped to this app registration can't, because Conditional Access evaluates the resource a token is requested for rather than the requesting client. The connector works whether or not you block the flow.
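You can also confirm this setting from the manifest JSON. This minimal sketch assumes the portal stores **Allow public client flows** as `isFallbackPublicClient` in the Microsoft Graph manifest format, or as `allowPublicClient` in the older format; check which name your manifest shows. The helper name is hypothetical.

```python
# Assumption: the setting appears under one of these two manifest property names.
SETTING_NAMES = ("isFallbackPublicClient", "allowPublicClient")


# Hypothetical helper, for illustration only.
def allows_public_client_flows(manifest: dict) -> bool:
    """Return True only if the setting is explicitly on; null or absent counts as off."""
    return any(manifest.get(name) is True for name in SETTING_NAMES)


print(allows_public_client_flows({"isFallbackPublicClient": True}))  # True
print(allows_public_client_flows({"isFallbackPublicClient": None}))  # False
```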

**4. Add and approve Microsoft Graph permissions**

Under **API permissions**, add these **Microsoft Graph** **Delegated permissions**, then select **Grant admin consent for \{your tenant name}** and confirm.

* `User.Read` (under **User**) and `offline_access` (under **OpenId permissions**). The connector always requests these two at sign-in, so they must be approved regardless of what you select under **Access** later.
* Every permission you plan to select under **Access** on the Config page. The eight Default permissions (`Mail.Read`, `Mail.Read.Shared`, `Calendars.Read`, `Calendars.Read.Shared`, `Files.Read.All`, `Sites.Read.All`, `Chat.Read`, `OnlineMeetings.Read`) are pre-selected there. See [Choose which Microsoft 365 permissions to allow](#choose-which-microsoft-365-permissions-to-allow) for what each one does.

The **Grant admin consent** step approves these permissions once for every member of your Microsoft tenant, so individual members are not asked to approve them again when they sign in. Until you complete this step, members see Entra error `AADSTS65001` at sign-in (or, on tenants that allow members to approve permissions themselves, a per-member consent prompt).
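The permissions to approve are your **Access** selection plus the two that the connector always requests. This minimal sketch compares that set with what the app registration has approved. It assumes you type both lists in by hand; the constant and helper names are hypothetical.

```python
# Permission names come from this page; the Python names are hypothetical.
ALWAYS_REQUESTED = {"User.Read", "offline_access"}
DEFAULT_ACCESS = {
    "Mail.Read", "Mail.Read.Shared", "Calendars.Read", "Calendars.Read.Shared",
    "Files.Read.All", "Sites.Read.All", "Chat.Read", "OnlineMeetings.Read",
}


def missing_consent(selected: set[str], approved: set[str]) -> list[str]:
    """Return requested permissions that the app registration has not approved."""
    return sorted((ALWAYS_REQUESTED | selected) - approved)


# Made-up case: the defaults and User.Read are approved, offline_access is not.
print(missing_consent(DEFAULT_ACCESS, DEFAULT_ACCESS | {"User.Read"}))
# ['offline_access']
```

A non-empty result lists the permissions to add under **API permissions** before you select **Grant admin consent** again.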

> [!NOTE]
>
> A delegated permission lets the application act on a member's behalf, limited to whatever that member can already do. It does not let Claude see content the member cannot see. For example, granting `Files.Read.All` lets Claude read files the signed-in member can open, not every file in your tenant.

**5. Copy the two IDs**

On the application's **Overview** page, copy the **Application (client) ID** and the **Directory (tenant) ID**.

### Allow outbound network access

The connector calls Microsoft directly from each member's device, so devices need outbound HTTPS access to the Microsoft Entra and Microsoft Graph hosts for your cloud.

| Azure cloud | Sign-in host | Microsoft Graph host |
| - | - | - |
| Commercial and GCC | `login.microsoftonline.com` | `graph.microsoft.com` |
| US Government GCC-High | `login.microsoftonline.us` | `graph.microsoft.us` |
| US Government DoD | `login.microsoftonline.us` | `dod-graph.microsoft.us` |

Downloads of OneDrive and SharePoint files also need access to your Microsoft tenant's SharePoint and OneDrive hosts. For Office documents, such as Word and PowerPoint files, also allow `*.svc.ms`, which Microsoft lists with its SharePoint and OneDrive endpoints for each of these clouds. See the network hosts step of [Set up the local connector](/docs/third-party/claude-desktop/connectors-m365-local#set-up-the-local-connector) in the Claude Desktop documentation.

No outbound access to any Anthropic host is needed for the connector's Microsoft 365 calls.
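To spot-check a device, you can try a TLS handshake with the two hosts for your cloud. This minimal sketch assumes the device connects directly on port 443, so it can report a host as blocked on a network that requires a proxy. It doesn't cover your SharePoint and OneDrive hosts or `*.svc.ms`. The helper names are hypothetical.

```python
import socket
import ssl
from typing import Callable

# (sign-in host, Microsoft Graph host), keyed by the Azure cloud value.
HOSTS = {
    "Commercial": ("login.microsoftonline.com", "graph.microsoft.com"),
    "US Government GCC-High": ("login.microsoftonline.us", "graph.microsoft.us"),
    "US Government DoD": ("login.microsoftonline.us", "dod-graph.microsoft.us"),
}


# Hypothetical helper. Assumption: direct connection, no proxy.
def tls_reachable(host: str, timeout: float = 5.0) -> bool:
    """Return True if a verified TLS handshake with host:443 succeeds."""
    context = ssl.create_default_context()
    try:
        with socket.create_connection((host, 443), timeout=timeout) as sock:
            with context.wrap_socket(sock, server_hostname=host):
                return True
    except OSError:  # covers DNS failures, timeouts, and TLS errors
        return False


# Hypothetical helper. The probe is a parameter so it can be swapped out.
def blocked_hosts(cloud: str, probe: Callable[[str], bool] = tls_reachable) -> list[str]:
    """Return the hosts for this cloud that the probe could not reach."""
    return [host for host in HOSTS[cloud] if not probe(host)]
```

Run `blocked_hosts("Commercial")` on the member's device. An empty list means both handshakes succeeded.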

## Configure the connector on the Config page

On the [Config](/docs/government/org-admin/configuration) page, select the **Integrations** category, expand the **Microsoft 365** card, and fill in the form.

| Field | What to enter |
| - | - |
| **Tenant ID** | The **Directory (tenant) ID** from the application's Overview page. |
| **Client ID** | The **Application (client) ID** from the application's Overview page. |
| **Azure cloud** | **Commercial** for most tenants, including Microsoft 365 GCC. Choose **US Government GCC-High** or **US Government DoD** only if your Microsoft tenant is in one of those clouds. |
| **Access** | See [Choose which Microsoft 365 permissions to allow](#choose-which-microsoft-365-permissions-to-allow). |
| **Optional tools** | Select **SharePoint lists and page publishing** or **Sharing links** to give Claude those tools. Both are off by default and need Claude Desktop 19.9903.0 or later. The tools that make changes also need a [write permission](#write-access). |
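A quick check of the values before you enter them can catch copy-and-paste mistakes. This minimal sketch is not the Config page's own validation. It assumes a hypothetical dictionary layout for the card, and it can't tell whether the IDs match a real application.

```python
import uuid

AZURE_CLOUDS = {"Commercial", "US Government GCC-High", "US Government DoD"}


def is_guid(value: str) -> bool:
    """Return True if value parses as a GUID."""
    try:
        uuid.UUID(value)
    except ValueError:
        return False
    return True


# Hypothetical helper; the dictionary keys are illustrative, not a product schema.
def check_card(card: dict) -> list[str]:
    """Return one line per problem found in the planned card values."""
    tenant_id, client_id = card.get("tenant_id", ""), card.get("client_id", "")
    problems = []
    if not is_guid(tenant_id):
        problems.append("Tenant ID is not a GUID")
    if not is_guid(client_id):
        problems.append("Client ID is not a GUID")
    if tenant_id and tenant_id == client_id:
        problems.append("Tenant ID and Client ID are the same value")
    if card.get("azure_cloud") not in AZURE_CLOUDS:
        problems.append("unknown Azure cloud value")
    if not card.get("access"):
        problems.append("select at least one permission")
    return problems


# Made-up IDs. GCC tenants should use "Commercial".
print(check_card({
    "tenant_id": "aaaaaaaa-bbbb-cccc-dddd-eeeeeeeeeeee",
    "client_id": "11111111-2222-3333-4444-555555555555",
    "azure_cloud": "GCC",
    "access": ["Mail.Read"],
}))  # ['unknown Azure cloud value']
```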

Save the card. The connector reaches each member's Claude Desktop the next time it starts or the member signs in to Claude for Government.

To turn the connector off, clear both **Tenant ID** and **Client ID** and save the card at each level where it is set. Members who already have Claude Desktop open keep the connector until [the app relaunches](/docs/government/config/overview#when-changes-take-effect).

## Choose which Microsoft 365 permissions to allow

The **Access** picker controls which Microsoft Graph delegated permissions Claude Desktop requests when a member signs in. The permissions marked **Default** below are already selected when you first open the card and give read-only access to the member's mail, calendar, files, sites, Teams chat, and online meetings. At least one permission must be selected.

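Every permission you select here must also be added and approved on the Entra app registration (step 4 of [Register an application in Microsoft Entra](#register-an-application-in-microsoft-entra)). Writing and reading respond to the picker differently: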

* **Writing**: Claude Desktop offers a write action only when you select its permission here. To give groups different write permissions, set the card at the group scope on the Config page; see [Group-specific settings](/docs/government/config/overview#group-specific-settings).
* **Reading**: Microsoft Entra [grants every permission approved for the application](/docs/third-party/claude-desktop/connectors-m365-local-permissions#configure-scopes), requested or not, so clearing a **Default** permission here doesn't stop Claude from reading that content. To stop it, [revoke every permission that reads that content](#revoke-a-permission), including a `ReadWrite` one such as `Mail.ReadWrite`, or [give a group less read access](#give-a-group-less-read-access).
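The difference between the two rules can be modeled with mail as the example: writes follow what you select, and reads follow what Entra has approved. This is a minimal sketch of the rules above, not Claude Desktop's logic. It assumes every selected permission is also approved, and the function names are hypothetical.

```python
# Permission names come from this page; the function names are hypothetical.
MAIL_READERS = {"Mail.Read", "Mail.Read.Shared", "Mail.ReadWrite"}
MAIL_WRITERS = {"Mail.Send", "Mail.ReadWrite"}


def offered_mail_writes(selected: set[str]) -> set[str]:
    """Writing depends on the Access picker."""
    return selected & MAIL_WRITERS


def can_read_mail(approved: set[str]) -> bool:
    """Reading depends on what Entra has approved, selected or not."""
    return bool(approved & MAIL_READERS)


# Made-up case: no mail permission is selected, but Mail.ReadWrite is still approved.
selected = {"Calendars.Read"}
approved = {"Calendars.Read", "Mail.ReadWrite"}
print(offered_mail_writes(selected))  # set()
print(can_read_mail(approved))  # True
```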

### Read access

| Permission | What it lets Claude do |
| - | - |
| `Mail.Read` (Default) | Read the member's mail |
| `Mail.Read.Shared` (Default) | Read the member's mail and mail in mailboxes shared with the member |
| `Calendars.Read` (Default) | Read the member's calendar events |
| `Calendars.Read.Shared` (Default) | Read events on the member's calendars and shared calendars, and find free meeting times |
| `Files.Read.All` (Default) | Read files the member can open in OneDrive and SharePoint |
| `Sites.Read.All` (Default) | Read SharePoint site content and files the member can open |
| `Chat.Read` (Default) | Read the member's Teams chats |
| `OnlineMeetings.Read` (Default) | Read the member's online meetings |
| `MailboxSettings.Read` | Read the member's mailbox time zone so that dates in requests follow the member's local time rather than UTC |
| `People.Read` | Search for people by name or email address and, on Claude Desktop 19.9903.0 or later, see their contact details |
| `Team.ReadBasic.All` | List the member's teams in Microsoft Teams |
| `Channel.ReadBasic.All` | List the channels in the member's teams |

### Read access requiring administrator approval

These two permissions always require the **Grant admin consent** step in Entra, regardless of your tenant's user-consent policy. Until that step is done, sign-in fails for every member when either permission is requested.

| Permission | What it lets Claude do |
| - | - |
| `ChannelMessage.Read.All` | Search messages in the member's Teams chats and channels and, on Claude Desktop 1.49585.0 or later, read channel messages. Without it, `Chat.Read` still lets Claude list and read the member's chats. |
| `OnlineMeetingTranscript.Read.All` | Read meeting transcripts |

### Write access

Write permissions let Claude take actions in Microsoft 365 on the member's behalf, such as sending mail, creating calendar events, and replacing files. The connector is read-only unless you select at least one of these. Creating sharing links, publishing pages, and editing SharePoint lists also need the matching choice under [**Optional tools**](#configure-the-connector-on-the-config-page).

| Permission | What it lets Claude do |
| - | - |
| `Mail.Send` | Send mail, send drafts, and forward mail on the member's behalf. Forwarding and sending drafts also use a mail read permission (any of `Mail.Read`, `Mail.Read.Shared`, or `Mail.ReadWrite`) for pre-send checks. |
| `Mail.ReadWrite` | Create, edit, and delete drafts; trash, restore, and delete messages; mark messages read or unread; apply and remove categories on messages |
| `Calendars.ReadWrite` | Create, update, delete, and respond to calendar events |
| `Files.ReadWrite.All` | Create, replace, rename, move, copy, and delete files and folders the member can edit in OneDrive and SharePoint; create sharing links for people in your Microsoft tenant; publish pages on SharePoint sites |
| `Sites.ReadWrite.All` | Add, edit, and delete items in SharePoint lists |
| `ChatMessage.Send` | Send messages in the member's existing Teams chats |
| `ChannelMessage.Send` | Post messages to Teams channels |
| `Chat.Create` | Start new Teams chats |
| `MailboxSettings.ReadWrite` | Create and delete the member's mail rules, manage categories, and configure automatic replies |

These permissions apply only to the connector. In Cowork and Code, Claude can save files to a folder on the member's computer, and if OneDrive syncs that folder, those files reach OneDrive. To limit which folders members can pick, use [**Allowed workspace folders**](/docs/government/config/settings#allowed-workspace-folders).
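Some write actions need more than one setting. This minimal sketch lists those combinations. The action names and `is_available` are hypothetical, the pairing of each action with an **Optional tools** choice is inferred from the choice's label, and `permissions` is assumed to hold permissions that are both selected and approved.

```python
MAIL_READ = {"Mail.Read", "Mail.Read.Shared", "Mail.ReadWrite"}
LISTS_AND_PAGES = "SharePoint lists and page publishing"
SHARING_LINKS = "Sharing links"

# Hypothetical action names. Each value is:
# (write permission, any one of these permissions, Optional tools choice).
# Assumption: the Optional tools pairing is inferred from each choice's label.
REQUIREMENTS = {
    "send_mail": ("Mail.Send", set(), None),
    "send_draft": ("Mail.Send", MAIL_READ, None),
    "forward_mail": ("Mail.Send", MAIL_READ, None),
    "create_sharing_link": ("Files.ReadWrite.All", set(), SHARING_LINKS),
    "publish_page": ("Files.ReadWrite.All", {"Sites.Read.All"}, LISTS_AND_PAGES),
    "edit_list_item": ("Sites.ReadWrite.All", set(), LISTS_AND_PAGES),
}


def is_available(action: str, permissions: set[str], optional_tools: set[str]) -> bool:
    """Return True if the settings meet every requirement for the action."""
    write_permission, any_of, tool = REQUIREMENTS[action]
    if write_permission not in permissions:
        return False
    if any_of and not (any_of & permissions):
        return False
    return tool is None or tool in optional_tools


print(is_available("forward_mail", {"Mail.Send"}, set()))  # False
print(is_available("forward_mail", {"Mail.Send", "Mail.Read"}, set()))  # True
```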

### Revoke a permission

1. Clear the permission under **Access** on every card that uses the application.
2. In the Entra admin center, remove it from the app registration's **API permissions**.
3. Revoke it under **Enterprise applications** > your application > **Permissions**. For a permission on the **User consent** tab, which members approved themselves, follow [Microsoft's steps](https://learn.microsoft.com/en-us/entra/identity/enterprise-apps/manage-application-permissions).

Claude can keep using a revoked permission until the member's current access token expires, up to about 28 hours later. [Revoking the member's sessions](#what-members-see) can stop it sooner.
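Because a permission lives in three places, it is easy to miss one. This minimal sketch tracks which revocation steps remain and estimates the latest time the permission could still work. It assumes you record the current state by hand; the helper names, card names, and timestamp are hypothetical.

```python
from datetime import datetime, timedelta, timezone

MAX_TOKEN_LIFETIME = timedelta(hours=28)  # approximate upper bound from this page


# Hypothetical helpers, for illustration only.
def remaining_steps(
    permission: str,
    cards: dict[str, set[str]],  # card name -> permissions selected under Access
    api_permissions: set[str],  # listed on the app registration
    granted: set[str],  # listed under Enterprise applications > Permissions
) -> list[str]:
    """Return the places where the permission still has to be removed."""
    steps = [
        f"clear under Access on card: {name}"
        for name, access in cards.items()
        if permission in access
    ]
    if permission in api_permissions:
        steps.append("remove from API permissions")
    if permission in granted:
        steps.append("revoke under Enterprise applications")
    return steps


def usable_until(revoked_at: datetime) -> datetime:
    """Estimate the worst case when the member's sessions are not revoked."""
    return revoked_at + MAX_TOKEN_LIFETIME


print(usable_until(datetime(2025, 1, 6, 9, 0, tzinfo=timezone.utc)))
# 2025-01-07 13:00:00+00:00
```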

### Give a group less read access

1. [Register a second application](#register-an-application-in-microsoft-entra), and approve only the permissions that the group should have.
2. On the [group's card](/docs/government/config/overview#group-specific-settings), enter the second application's **Client ID**, under **Access** select only the permissions you approved in step 1, and save.
3. [Look up members of the group](/docs/government/config/overview#comparing-settings-across-levels) to confirm that they get the group's card. Look up anyone who is also in another group, because [a higher-priority group's settings would apply to them instead](/docs/government/config/overview#when-someone-belongs-to-more-than-one-group).
4. Have the group's members restart Claude Desktop and select **Connect** again.
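Step 3 matters because a member of two groups can end up on the broader application. This minimal sketch shows the effect of a higher-priority group's settings applying instead; the lookup in step 3 is the authority. All names and IDs are hypothetical.

```python
# group_cards is ordered from highest to lowest priority.
def client_id_for(
    member_groups: set[str],
    group_cards: list[tuple[str, str]],  # (group name, Client ID)
) -> str | None:
    """Return the Client ID from the first matching group card."""
    for group, client_id in group_cards:
        if group in member_groups:
            return client_id
    return None


# Hypothetical groups and placeholder IDs.
cards = [("analysts", "full-access-app"), ("contractors", "limited-app")]
print(client_id_for({"contractors"}, cards))  # limited-app
print(client_id_for({"contractors", "analysts"}, cards))  # full-access-app
```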

## What members see

After you save the card, **Microsoft 365** appears under **Plugins > Connectors** in each member's Claude Desktop (**Customize > Connectors** on [earlier versions](/docs/government/desktop/plugins#find-and-install-plugins)). The member selects **Connect** and signs in with their Microsoft work account. On devices that meet the brokered sign-in requirements below, this opens the operating system's account picker; otherwise, it opens the default browser.

After signing in, members can use the connector in Chat. It doesn't need Cowork or Advanced file analysis.

Sign-in tokens are stored encrypted on the member's device and persist across restarts, so members are not asked to sign in again each session. Selecting **Disconnect** deletes the connector's stored tokens from the device. On the brokered sign-in path, the device's work or school account is managed by the operating system and remains after Disconnect, and selecting **Connect** again shows the account picker.

To end a member's sign-in, revoke the member's sessions in the Entra admin center or, on the brokered sign-in path, remove the account from the device in Windows Settings (**Accounts > Access work or school**) or macOS Company Portal.

On Claude Desktop 1.49585.0 or later, revoking sessions takes effect within minutes where Microsoft's [Continuous Access Evaluation](https://learn.microsoft.com/en-us/entra/identity/conditional-access/concept-continuous-access-evaluation) applies. Where it doesn't apply, and on earlier versions, revoking sessions takes effect once the member's current access token expires.
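Fast revocation needs both conditions: a recent enough version and Continuous Access Evaluation. This minimal sketch applies that rule. It assumes version strings contain only dot-separated numbers; the helper names and the older sample version are hypothetical.

```python
# Assumption: versions look like "1.49585.0" (numeric parts only).
def parse_version(version: str) -> tuple[int, ...]:
    """Split a version into integers so that parts compare numerically."""
    return tuple(int(part) for part in version.split("."))


MIN_FAST_REVOCATION = parse_version("1.49585.0")


# Hypothetical helper, for illustration only.
def revocation_takes_effect(version: str, cae_applies: bool) -> str:
    """Describe when revoking the member's sessions takes effect."""
    if cae_applies and parse_version(version) >= MIN_FAST_REVOCATION:
        return "within minutes"
    return "when the current access token expires"


print(revocation_takes_effect("1.49585.0", True))  # within minutes
# Made-up older version.
print(revocation_takes_effect("1.9000.0", True))  # when the current access token expires
```

Compare versions as numbers: as text, `1.9000.0` sorts after `1.49585.0` even though it is the earlier version.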

### Brokered sign-in requirements

If your Conditional Access policies require a compliant or managed device, sign-in must carry a device-identity claim. Brokered sign-in provides that claim directly; browser sign-in provides it only when the browser itself is integrated with device identity (for example, Microsoft Edge signed in with the work account on an Entra-joined Windows device, or a macOS browser with the Enterprise SSO integration deployed).

Brokered sign-in requires the broker redirect URIs from step 2, **Allow public client flows** set to **Yes** (step 3), and the following on each device:

| Platform | Broker availability requirements |
| - | - |
| Windows | The device is joined or registered to Entra ID (Entra joined, Entra hybrid joined, or Entra registered). |
| macOS | The Mac is enrolled in device management and registered in Entra ID. **Intune Company Portal** is installed, and an **Extensible SSO** configuration profile of type **Redirect** pointed at the Microsoft Enterprise SSO plug-in is deployed through device management. |

When the broker is unavailable, Claude Desktop falls back to browser sign-in automatically.
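The device requirements above can be sketched as a predictor of which sign-in path a member gets. This is a minimal model for planning, not Claude Desktop's detection logic. It assumes steps 2 and 3 of the app registration are done, and the `Device` fields and function names are hypothetical.

```python
from dataclasses import dataclass


# Hypothetical inventory record; the field names are illustrative.
@dataclass
class Device:
    platform: str  # "windows" or "macos"
    in_entra: bool = False  # Windows: joined, hybrid joined, or registered; macOS: registered
    mdm_enrolled: bool = False  # enrolled in device management
    company_portal: bool = False  # Intune Company Portal is installed
    redirect_sso_profile: bool = False  # Extensible SSO profile of type Redirect


def broker_available(device: Device) -> bool:
    """Apply the per-platform requirements from the table."""
    if device.platform == "windows":
        return device.in_entra
    if device.platform == "macos":
        return (
            device.mdm_enrolled
            and device.in_entra
            and device.company_portal
            and device.redirect_sso_profile
        )
    return False


# Assumption: the redirect URIs and public client setting are already correct.
def sign_in_path(device: Device) -> str:
    """Return the expected path; browser is the fallback."""
    return "broker" if broker_available(device) else "browser"


print(sign_in_path(Device("windows", in_entra=True)))  # broker
print(sign_in_path(Device("macos", in_entra=True, mdm_enrolled=True)))  # browser
```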

## Common problems

| What the member sees | What it means | How to fix it |
| - | - | - |
| **Microsoft 365** is missing from the member's Claude Desktop | The connector is off for the member until a **Microsoft 365** card with a **Tenant ID** and a **Client ID** is in effect for them. | [Fill in the card](#configure-the-connector-on-the-config-page), then restart Claude Desktop. If it is still missing, [look the member up](/docs/government/config/overview#comparing-settings-across-levels) to see which level's card they get. |
| Entra error `AADSTS50011` at sign-in | One of the redirect URIs from step 2 is missing from the app registration, was entered with a different value, or was added under the **Web** platform instead of **Mobile and desktop applications**. The error message names the URI that Claude Desktop sent. | Compare it with step 2 and add or correct that URI under **Mobile and desktop applications**. |
| Entra error `AADSTS900971` at sign-in on macOS | No redirect URI is registered for macOS brokered sign-in. | Add `msauth.com.anthropic.claudefordesktop://auth` under **Mobile and desktop applications** (step 2). |
| Entra error `AADSTS65001` at sign-in, or a Microsoft consent prompt even though you selected **Grant admin consent** | The Microsoft Graph permissions have not been approved for the tenant, or a permission the connector requests is not listed under the app registration's **API permissions** (so **Grant admin consent** never covered it). | Confirm that every permission selected under **Access** on the Config page, plus `User.Read` and `offline_access`, is listed under the app registration's **API permissions**. Add any that are missing, then select **Grant admin consent** (step 4). |
| Entra error `AADSTS7000218` at sign-in | **Allow public client flows** is set to **No** on the app registration. | Set it to **Yes** (step 3). |
| Entra error `AADSTS53000` or `AADSTS53003` when Claude calls Microsoft 365 | A Conditional Access policy requires a compliant or managed device, and either sign-in fell back to the browser because brokered sign-in is not available, or the device does not satisfy the policy's grant control. | Meet the [brokered sign-in requirements](#brokered-sign-in-requirements) for the member's platform, confirm the device satisfies whichever grant control your policy applies (marked compliant, or hybrid joined), and restart Claude Desktop. If the error returns, have the member select **Disconnect**, then **Connect**. |
| Entra error `AADSTS700016` at sign-in | The **Client ID** or **Tenant ID** on the Config page does not match an application in the selected **Azure cloud**. | Re-check the Client ID and Tenant ID against the application's Overview page, and confirm that **Azure cloud** matches the cloud where you registered the application. |
| Sign-in or Claude's Microsoft 365 calls fail with a network error and no `AADSTS` code | The member's device cannot reach the Microsoft Entra or Microsoft Graph host for your Azure cloud. | Allow outbound HTTPS to the hosts listed under [Allow outbound network access](#allow-outbound-network-access). |
| Claude says it can't reach Outlook, OneDrive, SharePoint, or Teams | The member disconnected the connector, or switched it off in an earlier chat. It stays off in new chats until they turn it on. | Have the member go to **Plugins > Connectors** (**Customize > Connectors** on [earlier versions](/docs/government/desktop/plugins#find-and-install-plugins)) and select **Connect** if it shows, then turn on **Microsoft 365** in the **+** menu of a new chat. |
| A tool returns a permission error | The Microsoft Graph permission that tool needs is not approved on the app registration. | Add the permission under the app registration's **API permissions**, select **Grant admin consent** again, and then select the permission under **Access**. |
| Claude gives the wrong number of files in a OneDrive or SharePoint folder | Claude estimated the number or took it from a search, which can include files outside the folder. | Have the member ask Claude to open the folder and list every file as a numbered list, without using search results. |
| Claude finds a OneNote file but cannot open it | Claude cannot open OneNote notebooks or read their pages. | Have the member export the pages from OneNote as a PDF and save the PDF to OneDrive or SharePoint, where Claude can read it. |
| Claude reads a PDF or Office file but can't fill it in or change part of it | The connector gives Claude the file's text, not the file, whichever permissions you select. | Have the member download the file and attach it in Cowork, or in Chat with [**Advanced file analysis**](/docs/government/config/settings#advanced-file-analysis-in-chat) on. |
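If your help desk collects error text from members, the `AADSTS` rows above can be turned into a first-pass lookup. This is a minimal sketch: the hints are shortened from the table, and the `triage` helper and sample reports are made up rather than real Entra messages.

```python
import re

# Short versions of the fixes in the table.
HINTS = {
    "AADSTS50011": "Add or correct the named redirect URI (step 2).",
    "AADSTS900971": "Add the macOS broker redirect URI (step 2).",
    "AADSTS65001": "Add missing permissions, then grant admin consent (step 4).",
    "AADSTS7000218": "Set Allow public client flows to Yes (step 3).",
    "AADSTS53000": "Check brokered sign-in and device compliance.",
    "AADSTS53003": "Check brokered sign-in and device compliance.",
    "AADSTS700016": "Re-check Client ID, Tenant ID, and Azure cloud.",
}


# Hypothetical helper, for illustration only.
def triage(report: str) -> str:
    """Return the hint for the first AADSTS code found in the report."""
    match = re.search(r"AADSTS\d+", report)  # \d+ captures the whole code
    if match is None:
        return "No AADSTS code: match the symptom against the table."
    return HINTS.get(match.group(), f"{match.group()} is not listed on this page.")


# Made-up report text.
print(triage("Sign-in failed with AADSTS7000218"))
# Set Allow public client flows to Yes (step 3).
```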