# Connectors
Source: https://claude.com/docs/government/connectors/overview

Connectors let tenant administrators and organization owners add their agency's MCP servers to Claude. This page covers who receives them, authentication, OAuth redirect URIs, and tool policy.

> **Who this is for:** Tenant administrators and organization owners who want Claude to reach their agency's own systems (for example, an internal search service or a ticketing tool) from Claude Desktop and other Claude products.

Use this page to add Model Context Protocol (MCP) servers for your own systems, choose which Claude products receive each one, and set which of their tools are available to members.

A **connector** is a link between Claude and an external service. The service, your agency's own or a vendor's, runs an MCP server, which is a standard way for a service to publish a set of tools that Claude can call. You add the server once here, and Claude for Government delivers it to the products you select.

> [!NOTE]
>
> These cases are covered on other pages:
>
> * **The Microsoft 365 connector**: see [Set up the Microsoft 365 connector](/docs/government/connectors/microsoft-365)
> * **Plugins**: see [Manage plugins and connectors](/docs/government/config/plugins-and-connectors)

Video: Connectors and plugins (1 min 45 s). Narrated with an AI-generated voice, with on-screen captions.

[Transcript](/docs/government/video-walkthroughs#connectors-and-plugins)

## Who receives a connector

To see or add connectors, go to **Settings > Config** and open the **Connectors** card, under **Integrations**. A connector reaches the people whose settings you are editing when you add it: everyone in the [tenant](/docs/government/tenant-admin/configuration), everyone in an [organization](/docs/government/org-admin/configuration), or the members of one directory group, as described under [Group-specific settings](/docs/government/config/overview#group-specific-settings). In every case it is delivered only to the products you select, with the tool policy you set.

A connector added for a group does not always reach every member of the group. Only one group's settings, connectors included, apply to each person, as described under [When someone belongs to more than one group](/docs/government/config/overview#when-someone-belongs-to-more-than-one-group).

When the same connector name is added at more than one level, each member receives only the entry from the [most specific level](/docs/government/config/overview#how-settings-are-applied) that applies to them. That entry replaces the others as a whole, including its address, authentication, products, and tool policy.
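
A minimal sketch of this whole-entry replacement, for the tenant and organization levels, where the organization is the more specific one. The function, field names, and URLs are hypothetical and only model the rule; they are not a Claude for Government API.

```python
# Hypothetical model of the rule; names, fields, and URLs are assumptions.
def resolve_connectors(tenant, organization):
    """Return the connector entries that apply to one member, keyed by name."""
    resolved = {}
    # Least specific first, so the organization's entries overwrite the tenant's.
    for level in (tenant, organization):
        for name, entry in level.items():
            # The whole entry is replaced; fields are never merged.
            resolved[name] = entry
    return resolved


tenant = {"search": {"url": "https://search.example.com/mcp", "tools": {"query": "off"}}}
organization = {"search": {"url": "https://org-search.example.com/mcp", "tools": {}}}

resolved = resolve_connectors(tenant, organization)
print(resolved["search"]["tools"])  # {}
```

In this example the tenant's rule that switches `query` off does not carry over, because the organization's entry replaces the tenant's entry entirely.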

### Change or stop an inherited connector

Unless a level above has [locked](/docs/government/config/overview#locks) the **Connectors** card, you can change an inherited connector for the members at your level: click **Add connector** and create one with the same name. The inherited connector's details and stored secret are not copied, so you enter the server address, authentication, and tool policy again.

You cannot remove a connector inherited from a level above. If the card is not locked, you can stop the connector from reaching the members at your level: add one with the same name and select no products under **Apply to**.
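
The effect of a same-name connector with no products can be sketched as follows. The function, field names, and connector name are hypothetical, and the sketch assumes a lock means only the inherited entry counts.

```python
# Hypothetical model; function, fields, and names are assumptions.
def delivered_products(name, inherited, local, locked=False):
    """Return the products that receive the named connector at your level."""
    if locked:
        # Assumption: under a lock, only the inherited entry applies.
        entry = inherited.get(name)
    else:
        # An entry at your level takes priority over the inherited one.
        entry = local.get(name, inherited.get(name))
    return set(entry["products"]) if entry else set()


inherited = {"tickets": {"products": ["Claude Desktop"]}}
local = {"tickets": {"products": []}}  # same name, nothing selected under Apply to

print(delivered_products("tickets", inherited, local))  # set()
```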

## Adding a connector

Go to **Settings > Config**, open the **Connectors** card, and click **Add connector**. On the tenant Config page, you first choose whether organizations **May set their own value** or **Must use this value**. Choosing **Must use this value** stops organizations and groups from adding connectors or replacing yours.

### Server address and authentication

* **Name** is a short identifier for the connector. It can contain only letters a to z (in either case), digits, hyphens, and underscores. Claude Desktop shows members [the name](/docs/third-party/claude-desktop/configuration#managedmcpservers) with the capitalization you type. If you add a connector with a name already used at your level, even with different capitalization, the new connector replaces the existing one, tool policy included.
* **Server URL** is the address of the server's MCP endpoint. It must begin with `https://`. Enter the address the server answers on, not one that redirects to it. Claude Desktop [connects to it directly from each member's device](/docs/government/security/security-and-data-handling#connectors), so the server, and its sign-in provider if it uses OAuth, must be reachable from those devices. You do not need to ask Anthropic to allow either address.
* **Transport** selects how Claude talks to the server. Choose HTTP or SSE to match what your server supports.
* **Authentication** selects how Claude proves who it is to the server:
  * **None** is for a server that needs no sign-in. If the server asks for sign-in anyway, Claude Desktop [lets each member sign in](/docs/third-party/claude-desktop/mcp-sign-in#oauth-sign-in).
  * **Header (shared secret)** sends a fixed header (for example, an authorization token) with every request. The value is stored securely and shown as `••••` after you save, and each member's app receives the value.
  * **OAuth (members sign in)** has each member sign in on first use, and their tokens stay on their own machine. Choose it when the server's sign-in provider lets apps register themselves (dynamic client registration).
  * **OAuth (pre-registered app)** also has each member sign in, through an app you register with the server's sign-in provider ahead of time. Choose it when the provider has you create an app and copy its client ID.

Neither OAuth option stores a secret. If the server's sign-in provider requires a client secret, members can't connect to that server.
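
The choice among the authentication options can be sketched as a short decision function. The function and its parameters are hypothetical, and it assumes a server that needs credentials but does not use OAuth accepts a fixed header.

```python
# Hypothetical helper; the function and parameter names are assumptions.
def choose_authentication(needs_credentials, uses_oauth=False,
                          dynamic_registration=False, requires_client_secret=False):
    """Return the Authentication option to pick, or None if members can't connect."""
    if not needs_credentials:
        return "None"
    if not uses_oauth:
        # Assumption: the server accepts a fixed header such as a token.
        return "Header (shared secret)"
    if requires_client_secret:
        # Neither OAuth option stores a secret, so this server is unsupported.
        return None
    if dynamic_registration:
        return "OAuth (members sign in)"
    return "OAuth (pre-registered app)"


print(choose_authentication(True, uses_oauth=True))  # OAuth (pre-registered app)
```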

When you choose either OAuth option, a checkbox on the final step asks you to confirm that the server address is exactly the one you intend, because members are sent to a sign-in page that the server chooses. When sign-in happens somewhere other than the server itself (for example, when you set a tenant ID for a Microsoft Entra app), the checkbox names both that sign-in address and the server address.
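
The **Name** and **Server URL** rules can be checked before you open the wizard. This is a minimal sketch with a hypothetical function and example URLs; the wizard may apply checks beyond the ones listed on this page.

```python
import re

# Letters in either case, digits, hyphens, and underscores only.
NAME_PATTERN = re.compile(r"[A-Za-z0-9_-]+")


# Hypothetical helper; the function and field names are assumptions.
def add_connector(level, name, url):
    """Validate a connector and store it in one level's dictionary."""
    if not NAME_PATTERN.fullmatch(name):
        raise ValueError(f"invalid name: {name!r}")
    if not url.startswith("https://"):
        raise ValueError(f"URL must begin with https://: {url!r}")
    # The lowercase key makes names that differ only in case collide,
    # while the stored name keeps the capitalization members see.
    level[name.lower()] = {"name": name, "url": url}


level = {}
add_connector(level, "Search", "https://old.example.com/mcp")
add_connector(level, "SEARCH", "https://new.example.com/mcp")
print(len(level), level["search"]["name"])  # 1 SEARCH
```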

### Register an app for sign-in

For **OAuth (pre-registered app)**, add Claude Desktop's [redirect URI](/docs/third-party/claude-desktop/mcp-sign-in#oauth-sign-in), `http://127.0.0.1:53280/callback`, to the app's registration with your sign-in provider. If the registration uses another port or `localhost`, set **Callback port** or **Callback host** in the wizard to match. Have the app's client ID ready, and for a single-tenant Microsoft Entra app its tenant ID and scope as well.

For the Claude Code command-line tool, set **Callback port** to the port you registered for Claude Desktop. Also add `http://localhost:PORT/callback` to the registration, replacing `PORT` with that port. A connector with a tenant ID is not delivered to the command-line tool.
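
A minimal sketch that lists the redirect URIs to register for a given callback host and port. The function and its parameters are hypothetical; the default host, port, and path come from the Claude Desktop redirect URI.

```python
# Hypothetical helper; the function and parameter names are assumptions.
def redirect_uris(host="127.0.0.1", port=53280, include_cli=False):
    """Return the redirect URIs to add to the app's registration."""
    uris = [f"http://{host}:{port}/callback"]  # Claude Desktop
    if include_cli:
        # The command-line tool uses localhost with the same port.
        cli_uri = f"http://localhost:{port}/callback"
        if cli_uri not in uris:
            uris.append(cli_uri)
    return uris


for uri in redirect_uris(include_cli=True):
    print(uri)
# http://127.0.0.1:53280/callback
# http://localhost:53280/callback
```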

Enter the scope that your server's own API expects (for example, an `api://` scope for an app registered in your tenant). Do not enter Microsoft Graph scopes such as `Mail.Read`, because they would give the connector's server access to members' Microsoft 365 data.
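
One way to review the value before you save is to flag any scope outside your own API's prefix. This is a rough sketch, assuming space-separated scopes; the function, the `api://search-api/` prefix, and the scope name are hypothetical.

```python
# Hypothetical check; the function, prefix, and scope names are assumptions.
def scopes_to_review(scope, api_prefix):
    """Return the scopes that do not belong to your server's own API."""
    # Assumption: multiple scopes are separated by spaces, as in OAuth 2.0.
    return [s for s in scope.split() if not s.startswith(api_prefix)]


print(scopes_to_review("api://search-api/query Mail.Read", "api://search-api/"))
# ['Mail.Read']
```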

### Tool discovery

The wizard tries to list the tools the server offers, so that you can set policy on them. Discovery runs from your own browser and is best-effort; many servers cannot be reached this way (for example, because they require authentication or are on a private network), and you can always add tools by name on the next step instead.

Discovery can ask you to sign in to the server. The credential is used once in your browser for this probe and is never stored; it is separate from the **Authentication** choice on the Server step, which controls how members authenticate later.
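
If you add tools by name, the names are the ones the server returns for the MCP `tools/list` method. This sketch builds that JSON-RPC request and reads names from a response. It leaves out the transport, session initialization, and authentication, the helper functions and sample tools are hypothetical, and it is not a description of how the wizard itself probes the server.

```python
import json


# Hypothetical helpers; only the JSON-RPC message shapes come from MCP.
def tools_list_request(request_id, cursor=None):
    """Build the JSON-RPC body for an MCP tools/list request."""
    request = {"jsonrpc": "2.0", "id": request_id, "method": "tools/list"}
    if cursor is not None:
        request["params"] = {"cursor": cursor}  # ask for the next page
    return json.dumps(request)


def tool_names(response_text):
    """Return the tool names and the cursor for the next page, if any."""
    result = json.loads(response_text)["result"]
    return [tool["name"] for tool in result["tools"]], result.get("nextCursor")


# Sample response with made-up tools.
sample = json.dumps({"jsonrpc": "2.0", "id": 1, "result": {"tools": [
    {"name": "search_docs", "inputSchema": {"type": "object"}},
    {"name": "create_ticket", "inputSchema": {"type": "object"}},
]}})
print(tool_names(sample))  # (['search_docs', 'create_ticket'], None)
```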

### Products and tool policy

Under **Apply to**, tick the products that should receive this connector. **Microsoft 365** is the [Claude for Microsoft 365 add-in](/docs/government/deploy-microsoft-365/configure#before-you-begin), which cannot receive a connector that uses OAuth or that has any tool switched off.
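
The add-in's two restrictions can be sketched as a single check. The function and the `"on"`/`"off"` values are hypothetical stand-ins for the wizard's settings.

```python
# Hypothetical check; the function and policy values are assumptions.
def microsoft_365_can_receive(authentication, tool_policy):
    """Return True if the Microsoft 365 add-in can receive the connector."""
    uses_oauth = authentication.startswith("OAuth")  # covers both OAuth options
    has_tool_off = "off" in tool_policy.values()
    return not uses_oauth and not has_tool_off


print(microsoft_365_can_receive("Header (shared secret)", {"delete_ticket": "off"}))  # False
```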

Under **Tool policy**, switch each of the server's tools on or off, or leave it unlisted. On Claude Desktop, that tool policy shapes what members experience:

* A tool you switch off is blocked, so Claude cannot use it.
* A tool you switch on is available and [needs approval](/docs/third-party/claude-desktop/configuration#tool-permissions-for-managed-mcp-servers) each time Claude uses it, and members are not offered a lasting approval for it. Its permission control is locked, and hovering over it shows **Permission set by your admin**.
* A tool you do not list has no rule from your organization: nothing here blocks it or makes it ask first. The member's own choices, which can include a lasting approval, decide whether Claude asks before using it. To block a tool, list it and switch it off. To take your rule off a listed tool, remove its row.
* A tool with the **Widget tool** badge is made for the connector's widgets, the interactive pages it shows in Claude Desktop. When you switch one on, Claude Desktop treats it like a tool you do not list.

A widget can use an unlisted tool, or a tool that shows the badge and is switched on, without asking the member. It can't use any other listed tool, so a widget button that needs one fails. To let widgets use that tool, remove its row, which also removes your rule for it.
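
The tool policy rules for Claude and for widgets can be sketched side by side. The functions and return values are hypothetical, with `"on"`, `"off"`, and `None` standing for switched on, switched off, and unlisted.

```python
# Hypothetical model of the policy; names and values are assumptions.
def claude_permission(setting, widget_badge=False):
    """Return how Claude Desktop treats the tool when Claude uses it."""
    if setting == "off":
        return "blocked"
    if setting == "on" and not widget_badge:
        return "approval every time"
    # Unlisted tools, and widget tools switched on, follow the member's choices.
    return "member decides"


def widget_can_use(setting, widget_badge=False):
    """Return True if a widget can use the tool without asking the member."""
    return setting is None or (setting == "on" and widget_badge)


for setting in ("off", "on", None):
    for badge in (False, True):
        print(setting, badge, claude_permission(setting, badge), widget_can_use(setting, badge))
```

A tool that is switched on without the badge is usable by Claude after approval but not by a widget, which is why a widget button that needs it fails.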

A saved connector reaches members as described under [When changes take effect](/docs/government/config/overview#when-changes-take-effect).

### Connection to server failed

If **Connect** in Claude Desktop shows "Connection to server failed. You can try again.", first check that the device can reach the server's address, that the app you registered lists the redirect URI, and that no other program is using the callback port. When the registration doesn't list the redirect URI, the provider's own error page opens in the member's browser. When the server is unreachable or the port is in use, the member's [`main.log`](/docs/government/deploy-desktop/configure#troubleshooting) records the reason. [Troubleshoot sign-in](/docs/third-party/claude-desktop/mcp-sign-in#troubleshoot-sign-in) lists other causes.
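
A minimal sketch for checking reachability and the callback port from the member's device. The functions are hypothetical. The reachability check opens a plain TCP connection only, so it assumes a direct route and does not test proxies, TLS, or sign-in.

```python
import socket
import sys
from urllib.parse import urlsplit


# Hypothetical diagnostics; function names are assumptions.
def server_reachable(url, timeout=5.0):
    """Return True if a TCP connection to the URL's host and port succeeds."""
    parts = urlsplit(url)
    try:
        # Fall back to 443, the default port for https.
        with socket.create_connection((parts.hostname, parts.port or 443), timeout):
            return True
    except OSError:
        return False


def callback_port_free(port=53280, host="127.0.0.1"):
    """Return True if this process can bind the callback address."""
    with socket.socket(socket.AF_INET, socket.SOCK_STREAM) as sock:
        try:
            sock.bind((host, port))
            return True
        except OSError:
            return False


if __name__ == "__main__" and len(sys.argv) == 2:
    print("server reachable:", server_reachable(sys.argv[1]))
    print("callback port free:", callback_port_free())
```

Run the script with the connector's **Server URL** as its only argument, and pass a different port to `callback_port_free` if you changed **Callback port**.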

## Editing and removing a connector

To change a connector, edit it on the **Connectors** card. Changing the authentication method clears any stored secret and the app details saved for **OAuth (pre-registered app)**.

Click the remove button next to a connector to delete it; it is withdrawn from every product [when the change takes effect](/docs/government/config/overview#when-changes-take-effect). If you delete a connector that takes priority over an inherited connector with the same name, the inherited connector applies again.
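
Both behaviors, clearing saved credentials on a method change and falling back to an inherited connector on delete, can be sketched as follows. The functions, field names, and values are hypothetical.

```python
# Hypothetical model; functions, fields, and values are assumptions.
def change_authentication(connector, method):
    """Return a copy of the connector with a new authentication method."""
    updated = dict(connector)
    if method != connector["auth"]:
        # A method change drops the stored secret and pre-registered app details.
        updated.pop("secret", None)
        updated.pop("app", None)
    updated["auth"] = method
    return updated


def effective_connector(name, local, inherited):
    """Return the entry at your level if present, otherwise the inherited one."""
    return local.get(name, inherited.get(name))


inherited = {"search": {"auth": "None"}}
local = {"search": {"auth": "Header (shared secret)", "secret": "example-token"}}

changed = change_authentication(local["search"], "OAuth (members sign in)")
print(changed)  # {'auth': 'OAuth (members sign in)'}

del local["search"]
print(effective_connector("search", local, inherited))  # {'auth': 'None'}
```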